# Changelog

## [1.0.2](https://github.com/anthropics/anthropic-sdk-csharp/compare/Mcp-v1.0.1...Mcp-v1.0.2) (2026-12-10)

### Bug Fixes

* **deps:** require System.Text.Json 10.0.16

  This version fixes CVE-2026-128145. An app that pins System.Text.Json, System.Text.Encodings.Web or System.IO.Pipelines below 10.0.16 gets build error NU1605 (package downgrade detected) until it raises the pin. On .NET Framework, the same applies to Microsoft.Bcl.AsyncInterfaces.
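
  A minimal sketch of the raised pins, assuming the app is an SDK-style project that pins these packages with `PackageReference` in its `.csproj`. The MSBuild condition is one possible way to scope the .NET Framework pin, not something this package prescribes.

  ```xml
  <!-- Assumption: the app pins these packages directly; keep only the lines it already has. -->
  <ItemGroup>
    <PackageReference Include="System.Text.Json" Version="10.0.16" />
    <PackageReference Include="System.Text.Encodings.Web" Version="10.0.16" />
    <PackageReference Include="System.IO.Pipelines" Version="10.0.16" />
  </ItemGroup>

  <!-- Illustrative condition: this group applies only to .NET Framework targets. -->
  <ItemGroup Condition="'$(TargetFrameworkIdentifier)' == '.NETFramework'">
    <PackageReference Include="Microsoft.Bcl.AsyncInterfaces" Version="10.0.16" />
  </ItemGroup>
  ```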

## [1.0.1](https://github.com/anthropics/anthropic-sdk-csharp/compare/Mcp-v1.0.0...Mcp-v1.0.1) (2026-12-07)

### Bug Fixes

* **deps:** require System.Text.Json 10.0.13

  An app that pins System.Text.Json below 10.0.13 gets build error NU1605 (package downgrade detected) until it raises the pin.

## 1.0.0 (2026-10-21)

### ⚠ BREAKING CHANGES

* **api:** add support for new API version 2026-10-21
* this package now requires `Anthropic` 13.0.0 or later
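
A minimal sketch of meeting the `Anthropic` requirement, assuming the app references `Anthropic` directly with `PackageReference` in an SDK-style `.csproj`:

```xml
<!-- Assumption: the app has its own direct reference to Anthropic. -->
<ItemGroup>
  <!-- NuGet reads a bare version as a minimum, so this means 13.0.0 or later. -->
  <PackageReference Include="Anthropic" Version="13.0.0" />
</ItemGroup>
```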

### Features

* **api:** add support for new API version 2026-10-21

### Chores

* starting with this version, this package is licensed under the Apache License, Version 2.0; see `LICENSE-MIT` for the versions published before it
